# Jira Cloud REST API — Endpoint Reference

All requests go to `${JIRA_BASE}` (your site, e.g. `https://your-domain.atlassian.net`) with:

```
Authorization: Basic <base64(email:api_token)>      # curl -u handles this for you
Accept: application/json
Content-Type: application/json                      # on any request with a body
```

Platform API is under `/rest/api/3/`; Agile API is under `/rest/agile/1.0/`. Official docs:
`https://developer.atlassian.com/cloud/jira/platform/rest/v3/` and
`https://developer.atlassian.com/cloud/jira/software/rest/`.
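
A minimal sketch of building those headers without curl, using only the standard library. The
`build_request` helper and its parameters are hypothetical names chosen for illustration; it
constructs the request but does not send it.

```python
import base64
import json
import urllib.request


def build_request(base, email, api_token, method, path, body=None):
    """Hypothetical helper: build an authenticated Jira Cloud request."""
    # base64("email:api_token"), the same value `curl -u` sends.
    credentials = base64.b64encode(f"{email}:{api_token}".encode()).decode("ascii")
    headers = {"Authorization": f"Basic {credentials}", "Accept": "application/json"}
    data = None
    if body is not None:
        # Content-Type is only needed when there is a body.
        data = json.dumps(body).encode()
        headers["Content-Type"] = "application/json"
    url = base.rstrip("/") + path
    return urllib.request.Request(url, data=data, headers=headers, method=method)
```

Passing the result to `urllib.request.urlopen` with `GET /rest/api/3/myself` is a quick way to check
that the credentials work.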

## Table of contents

- [Myself & users](#myself--users)
- [JQL search](#jql-search)
- [Issues](#issues)
- [Issue fields & ADF](#issue-fields--adf)
- [Comments](#comments)
- [Transitions & workflows](#transitions--workflows)
- [Attachments](#attachments)
- [Issue links & remote links](#issue-links--remote-links)
- [Worklogs](#worklogs)
- [Projects](#projects)
- [Versions & components](#versions--components)
- [Boards, sprints, epics (Agile)](#boards-sprints-epics-agile)
- [Filters & dashboards](#filters--dashboards)
- [Permissions & groups](#permissions--groups)
- [Webhooks](#webhooks)
- [JQL reference](#jql-reference)
- [Cross-cutting notes](#cross-cutting-notes)

---

## Myself & users

- **`GET /rest/api/3/myself`** — The authenticated user. Good sanity check.
- **`GET /rest/api/3/user`** — One user. Param: `accountId`.
- **`GET /rest/api/3/user/search`** — Params: `query` (matches name/email), `maxResults`.
- **`GET /rest/api/3/user/assignable/search`** — Users who can be assigned. Params: `query`, `project` or `issueKey`.
- **`GET /rest/api/3/user/assignable/multiProjectSearch`** — Params: `query`, `projectKeys`.
- **`GET /rest/api/3/user/picker`** — Typeahead for @-mentions. Param: `query`.
- **`GET /rest/api/3/users/search`** — All users (paged with `startAt`/`maxResults`).
- **`GET /rest/api/3/groupuserpicker`** — Users + groups. Param: `query`.

Users are identified by **`accountId`** everywhere. Jira Cloud hides emails unless the user has made
them public; don't rely on `emailAddress` being present.
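
A small sketch of resolving a person to an `accountId` without depending on email. It assumes
`/user/search` returns a JSON array of user objects carrying `displayName`; both helper names are
hypothetical.

```python
def pick_account_id(users, display_name):
    """Hypothetical helper: return the accountId of the single matching user."""
    # Assumption: each user object has a `displayName` key.
    matches = [u for u in users if u.get("displayName") == display_name]
    if len(matches) != 1:
        # Fail on zero or several matches rather than guess the wrong person.
        raise LookupError(f"expected 1 match for {display_name!r}, got {len(matches)}")
    return matches[0]["accountId"]


def user_label(user):
    """Hypothetical helper: show the email if visible, else fall back to accountId."""
    return user.get("emailAddress") or user["accountId"]
```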

## JQL search

- **`GET/POST /rest/api/3/search/jql`** — Enhanced JQL search, the only supported search.
  - POST body: `{"jql","fields":[...],"maxResults","nextPageToken","expand","properties":[...],"fieldsByKeys","reconcileIssues":[...]}`.
  - `jql` must be bounded (≥1 filter clause).
  - `fields` defaults to `id` only, so always pass it.
  - `expand` is a comma-delimited *string*, not an array.
  - `maxResults` defaults to 50, up to 5000 when only `id`/`key` is requested.
  - Response: `{issues, isLast, nextPageToken}`. Pass `nextPageToken` back to continue; it's absent on the last page. No total count.
- **`GET/POST /rest/api/3/search`** — **Removed**, returns `410 Gone` (CHANGE-2046). Same for `/rest/api/3/search/id`. Migrate to `/search/jql`.
- **`POST /rest/api/3/search/approximate-count`** — Fast approximate count for a JQL. Body: `{"jql"}`. Response: `{"count"}`. Useful since `/search/jql` doesn't return a total.
- **`POST /rest/api/3/jql/parse`** — Validate + show parsed structure. Body: `{"queries":["..."]}`.
- **`GET /rest/api/3/jql/autocompletedata`** — JQL fields, functions, and reserved words for autocomplete.
- **`GET /rest/api/3/jql/autocompletedata/suggestions`** — Field value suggestions. Params: `fieldName`, `fieldValue`.

`fields` in the search body controls which fields each issue carries. Use `"*all"` (slow),
`"*navigable"`, or an explicit list. `expand` can include `changelog`, `renderedFields`, `names`,
`schema`, `transitions`, and `editmeta`.
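
A minimal sketch of the token-based paging loop for `/search/jql`. The `post(path, body)` callable
is an assumption: any function that sends an authenticated JSON POST and returns the decoded
response. `search_all` is a hypothetical name.

```python
def search_all(post, jql, fields, page_size=50):
    """Hypothetical helper: yield every issue matching `jql`, page by page."""
    # Always send `fields`; otherwise only `id` comes back.
    body = {"jql": jql, "fields": list(fields), "maxResults": page_size}
    while True:
        # Assumption: `post` handles auth and JSON encoding/decoding.
        page = post("/rest/api/3/search/jql", body)
        yield from page.get("issues", [])
        token = page.get("nextPageToken")
        if not token:  # absent on the last page
            return
        body = {**body, "nextPageToken": token}
```

Because there is no total in the response, a generator fits well: the caller can stop early without
fetching the remaining pages.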

## Issues

- **`GET /rest/api/3/issue/{keyOrId}`** — One issue. Params: `fields`, `expand`, `properties`.
- **`POST /rest/api/3/issue`** — Create. Body: `{"fields":{"project":{"key"},"issuetype":{"name"|"id"},"summary","description":<ADF>,"priority":{"name"},"labels":[],"assignee":{"accountId"},"components":[{"name"}],"fixVersions":[{"name"}],"parent":{"key"},"customfield_NNNNN":...}}`. Returns `{key,id,self}`.
- **`PUT /rest/api/3/issue/{keyOrId}`** — Update. Body: `{"fields":{...}}` (set) and/or `{"update":{"labels":[{"add":"x"},{"remove":"y"}]}}` (operations). `204` on success.
- **`DELETE /rest/api/3/issue/{keyOrId}`** — Delete. Param: `deleteSubtasks=true` if it has subtasks.
- **`POST /rest/api/3/issue/bulk`** — Bulk create. Body: `{"issueUpdates":[{"fields":{...}}, ...]}`. Up to 50.
- **`PUT /rest/api/3/issue/{keyOrId}/assignee`** — Assign. Body: `{"accountId":"..."}`, `{"accountId":null}` (unassign), or `{"accountId":"-1"}` (project's default assignee).
- **`GET/POST/DELETE /rest/api/3/issue/{keyOrId}/watchers`** — Watchers. POST body is a bare JSON string: `"accountId"`. DELETE has no body — pass `?accountId=...` as a query param.
- **`GET/POST/DELETE /rest/api/3/issue/{keyOrId}/votes`** — Read votes / vote / unvote.
- **`GET /rest/api/3/issue/{keyOrId}/changelog`** — History (paged). Alternative to `expand=changelog`.
- **`GET /rest/api/3/issue/{keyOrId}/editmeta`** — Fields editable on this issue (respects screen config).
- **`GET /rest/api/3/issue/createmeta/{projectKey}/issuetypes`** — Issue types available in a project. Paginated; array under `.issueTypes`.
- **`GET /rest/api/3/issue/createmeta/{projectKey}/issuetypes/{typeId}`** — Required and available fields for that type; read this before creating an issue. Paginated; array under `.fields`. Each entry: `{key, name, required, schema, allowedValues}`.
- **`GET /rest/api/3/issue/{keyOrId}/properties`** — List entity properties (arbitrary JSON attached to the issue).
- **`GET/PUT/DELETE /rest/api/3/issue/{keyOrId}/properties/{key}`** — One property.
- **`PUT /rest/api/3/issue/archive`** — Archive issues. Body: `{"issueIdsOrKeys":["PROJ-1"]}`. Premium feature.
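
Two patterns from this list can be sketched as plain functions: checking a create payload against
the `createmeta` field entries, and building an `update` body that edits labels without overwriting
the whole list. The helper names are hypothetical.

```python
def missing_required(meta_fields, fields):
    """Hypothetical helper: keys that createmeta marks required but `fields` omits."""
    return [
        entry["key"]
        for entry in meta_fields
        if entry["required"]
        and entry["key"] not in fields
    ]


def label_update(add=(), remove=()):
    """Hypothetical helper: PUT body using `update` operations on labels."""
    operations = [{"add": label} for label in add]
    operations += [{"remove": label} for label in remove]
    return {"update": {"labels": operations}}
```

Setting `fields.labels` replaces the full list, so `update` operations are usually the safer choice
when other people may be editing the same issue.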

## Issue fields & ADF

- **`GET /rest/api/3/field`** — All fields (system + custom) with `id`, `key`, `name`, `schema`. Custom fields are `customfield_NNNNN`.
- **`GET /rest/api/3/field/search`** — Search fields. Params: `query`, `type` (`custom`/`system`), `orderBy`.
- **`GET /rest/api/3/field/{fieldId}/context`** — Field contexts (which projects/issue types a custom field applies to).
- **`GET /rest/api/3/field/{fieldId}/context/{contextId}/option`** — Options for a select-list custom field (per context — get the `contextId` from the call above).
- **`GET /rest/api/3/issuetype`** — All issue types.
- **`GET /rest/api/3/priority/search`** — Priorities (paged; list-all endpoint is deprecated).
- **`GET /rest/api/3/resolution/search`** — Resolutions (paged; list-all endpoint is deprecated).
- **`GET /rest/api/3/status`** — All statuses. `/rest/api/3/status/{idOrName}` for one.
- **`GET /rest/api/3/statuscategory`** — `To Do` / `In Progress` / `Done` rollups.
- **`GET /rest/api/3/label`** — All labels (paged).

**Atlassian Document Format (ADF).** `description` and comment bodies are ADF, a JSON tree:

```json
{"type": "doc", "version": 1, "content": [
  {"type": "paragraph", "content": [
    {"type": "text", "text": "Plain text "},
    {"type": "text", "text": "bold", "marks": [{"type": "strong"}]},
    {"type": "text", "text": ", see "},
    {"type": "text", "text": "PROJ-99", "marks": [{"type": "link", "attrs": {"href": "https://..."}}]}
  ]},
  {"type": "bulletList", "content": [
    {"type": "listItem", "content": [{"type": "paragraph", "content": [{"type": "text", "text": "item"}]}]}
  ]},
  {"type": "codeBlock", "attrs": {"language": "python"}, "content": [{"type": "text", "text": "print(1)"}]}
]}
```

Common block nodes: `paragraph`, `heading` (attrs `{level:1..6}`), `bulletList`, `orderedList`,
`listItem`, `codeBlock`, `blockquote`, `rule`, `table`/`tableRow`/`tableCell`, `mediaSingle`,
`panel` (attrs `{panelType:"info"|"note"|"warning"|"error"|"success"}`). Inline marks: `strong`,
`em`, `code`, `strike`, `underline`, `link`, `textColor`. Mention a user with
`{"type":"mention","attrs":{"id":"<accountId>"}}`.
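
Hand-writing the tree gets noisy quickly. A sketch of tiny constructors for the nodes listed above;
the function names and the sample account ID and URL are hypothetical.

```python
def text(value, *marks):
    """Inline text node; `marks` is only included when non-empty."""
    node = {"type": "text", "text": value}
    if marks:
        node["marks"] = list(marks)
    return node


def link(href):
    return {"type": "link", "attrs": {"href": href}}


def mention(account_id):
    return {"type": "mention", "attrs": {"id": account_id}}


def paragraph(*inline):
    return {"type": "paragraph", "content": list(inline)}


def doc(*blocks):
    """Root node that every ADF value must start with."""
    return {"type": "doc", "version": 1, "content": list(blocks)}


# Placeholder account ID and URL, for illustration only.
description = doc(
    paragraph(
        mention("abc123"),
        text(" please review "),
        text("the spec", link("https://example.com/spec"), {"type": "strong"}),
    )
)
```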

To make ADF human-readable, request `expand=renderedFields` for HTML, or walk the tree and
concatenate its `text` nodes.
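
A minimal sketch of the tree walk. `adf_to_text` is a hypothetical name; ending a line after each
paragraph, heading, or code block and rendering mentions as `@<id>` are choices made here, not ADF
rules.

```python
# Assumption: these node types are the ones that should end a line.
LINE_NODES = {"paragraph", "heading", "codeBlock"}


def adf_to_text(node):
    """Hypothetical helper: flatten an ADF tree to plain text, dropping marks."""
    if node is None:  # treat an unset field as empty
        return ""
    if node["type"] == "text":
        return node["text"]
    if node["type"] == "mention":
        return "@" + node["attrs"]["id"]
    inner = "".join(adf_to_text(child) for child in node.get("content", []))
    return inner + "\n" if node["type"] in LINE_NODES else inner
```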

## Comments

- **`GET /rest/api/3/issue/{keyOrId}/comment`** — List (paged, under `.comments`). Params: `orderBy` (`created`/`-created`), `expand=renderedBody`.
- **`POST /rest/api/3/issue/{keyOrId}/comment`** — Add. Body: `{"body":<ADF>, "visibility":{"type":"role","value":"Developers"}}`.
- **`GET/PUT/DELETE /rest/api/3/issue/{keyOrId}/comment/{id}`** — One comment.
- **`POST /rest/api/3/comment/list`** — Bulk-fetch by IDs. Body: `{"ids":[...]}`.
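
A sketch of the add-comment body: plain text wrapped in a one-paragraph ADF document, optionally
restricted to a project role. `comment_payload` is a hypothetical helper name.

```python
def comment_payload(message, role=None):
    """Hypothetical helper: body for POST /issue/{keyOrId}/comment."""
    payload = {
        "body": {
            "type": "doc",
            "version": 1,
            "content": [
                {"type": "paragraph", "content": [{"type": "text", "text": message}]}
            ],
        }
    }
    if role is not None:
        # Only add `visibility` when the comment should be role-restricted.
        payload["visibility"] = {"type": "role", "value": role}
    return payload
```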

## Transitions & workflows

- **`GET /rest/api/3/issue/{keyOrId}/transitions`** — Valid transitions **from the current status**. Param: `expand=transitions.fields` to see which fields each transition requires.
- **`POST /rest/api/3/issue/{keyOrId}/transitions`** — Perform. Body: `{"transition":{"id":"31"},"fields":{"resolution":{"name":"Done"}},"update":{"comment":[{"add":{"body":<ADF>}}]}}`. `204` on success.
- **`GET /rest/api/3/workflows/search`** — Workflow definitions.
- **`GET /rest/api/3/workflowscheme/project`** — Which scheme a project uses. Param: `projectId`.
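
Transition IDs depend on the workflow, so looking one up per issue is safer than hardcoding `"31"`.
A sketch that picks a transition by target status, assuming the GET response has the shape
`{"transitions": [{"id", "name", "to": {"name"}}]}`; `transition_payload` is a hypothetical name.

```python
def transition_payload(response, target_status, resolution=None):
    """Hypothetical helper: POST body that moves an issue to `target_status`."""
    for transition in response["transitions"]:
        # Assumption: `to.name` holds the status the transition leads to.
        if transition["to"]["name"].casefold() == target_status.casefold():
            payload = {"transition": {"id": transition["id"]}}
            if resolution is not None:
                payload["fields"] = {"resolution": {"name": resolution}}
            return payload
    # Only transitions valid from the current status are listed.
    raise LookupError(f"no transition to {target_status!r} from the current status")
```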

## Attachments

- **`POST /rest/api/3/issue/{keyOrId}/attachments`** — Upload. `Content-Type: multipart/form-data`, field name `file`, header `X-Atlassian-Token: no-check` (required; disables the XSRF check).
  - Example: `curl -F "file=@-;filename=screenshot.png;type=image/png" -H "X-Atlassian-Token: no-check" URL < path.png`.
  - Send the file on stdin with a plain name you typed and its `type` (`application/octet-stream` if unsure), never as `file=@NAME` or with the original name in `filename=`: curl reads `,`, `;` and `"` in a name as more files and options.
  - For a file someone else named, get the path into `$f` (`find DIR -type f`, which skips symlinks) and use `< "$f"`.
- **`GET/DELETE /rest/api/3/attachment/{id}`** — Metadata / delete.
- **`GET /rest/api/3/attachment/content/{id}`** — Download the raw bytes (303 redirect — use `-L`).
- **`GET /rest/api/3/attachment/thumbnail/{id}`** — Thumbnail (images only).
- **`GET /rest/api/3/attachment/meta`** — Global attachment settings (max size, enabled).
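
The same upload can be assembled without curl. This sketch builds the multipart body by hand and
applies the plain-name rule by rejecting anything outside a small character set; the helper name
and that allow-list are assumptions. Auth headers still need to be added before sending.

```python
import re
import uuid


def multipart_upload(data, filename, content_type="application/octet-stream"):
    """Hypothetical helper: return (headers, body) for an attachment upload."""
    # Assumed allow-list: keeps quotes and line breaks out of the part header.
    if not re.fullmatch(r"[A-Za-z0-9._-]+", filename):
        raise ValueError(f"use a plain file name, got {filename!r}")
    boundary = uuid.uuid4().hex  # random, so unlikely to occur in `data`
    head = (
        f"--{boundary}\r\n"
        f'Content-Disposition: form-data; name="file"; filename="{filename}"\r\n'
        f"Content-Type: {content_type}\r\n\r\n"
    )
    body = head.encode("ascii") + data + f"\r\n--{boundary}--\r\n".encode("ascii")
    headers = {
        "Content-Type": f"multipart/form-data; boundary={boundary}",
        "X-Atlassian-Token": "no-check",  # required by the endpoint
    }
    return headers, body
```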

## Issue links & remote links

- **`GET /rest/api/3/issueLinkType`** — Available link types (`Blocks`, `Cloners`, `Duplicate`, `Relates`, custom).
- **`POST /rest/api/3/issueLink`** — Create. Body: `{"type":{"name":"Blocks"},"inwardIssue":{"key"},"outwardIssue":{"key"},"comment":{"body":<ADF>}}`.
- **`GET/DELETE /rest/api/3/issueLink/{id}`** — One link.
- **`GET/POST /rest/api/3/issue/{keyOrId}/remotelink`** — External web links. POST body: `{"object":{"url","title","summary","icon":{"url16x16"}}}`.
- **`GET/PUT/DELETE /rest/api/3/issue/{keyOrId}/remotelink/{id}`** — One remote link.

## Worklogs

- **`GET/POST /rest/api/3/issue/{keyOrId}/worklog`** — List / log time. POST body: `{"timeSpent":"3h 30m","started":"2025-06-01T10:00:00.000+0000","comment":<ADF>}`. Or `timeSpentSeconds`.
- **`GET/PUT/DELETE /rest/api/3/issue/{keyOrId}/worklog/{id}`** — One worklog.
- **`GET /rest/api/3/worklog/updated`** — IDs of worklogs changed since a timestamp, for incremental sync.
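
The `started` value above has milliseconds and an offset without a colon (`+0000`), which is not
what Python's `isoformat()` produces. A sketch that matches that layout; the helper names are
hypothetical.

```python
from datetime import datetime, timedelta, timezone


def jira_timestamp(moment):
    """Hypothetical helper: format like 2025-06-01T10:00:00.000+0000."""
    if moment.tzinfo is None:
        raise ValueError("pass a timezone-aware datetime")
    millis = moment.microsecond // 1000
    # %z renders the offset as +HHMM, with no colon.
    return moment.strftime(f"%Y-%m-%dT%H:%M:%S.{millis:03d}%z")


def worklog_payload(started, duration):
    """Hypothetical helper: POST body using `timeSpentSeconds`."""
    return {
        "started": jira_timestamp(started),
        "timeSpentSeconds": int(duration.total_seconds()),
    }


payload = worklog_payload(
    datetime(2025, 6, 1, 10, 0, tzinfo=timezone.utc), timedelta(hours=3, minutes=30)
)
```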

## Projects

- **`GET /rest/api/3/project/search`** — Paged project list. Params: `query`, `typeKey`, `categoryId`, `orderBy`, `expand`, `status` (`live`/`archived`/`deleted`). Returns `{values,startAt,maxResults,total,isLast}`.
- **`GET /rest/api/3/project/{keyOrId}`** — One project. Param: `expand=description,lead,issueTypes,url,projectKeys,permissions,insight`.
- **`POST /rest/api/3/project`** — Create. Body: `{"key","name","projectTypeKey":"software"|"business"|"service_desk","projectTemplateKey","leadAccountId","description"}`.
- **`PUT/DELETE /rest/api/3/project/{keyOrId}`** — Update / delete.
- **`GET /rest/api/3/project/{keyOrId}/statuses`** — Statuses per issue type for this project.
- **`GET /rest/api/3/project/{keyOrId}/role`** — Roles; each maps to a URL for members.
- **`GET /rest/api/3/project/{keyOrId}/properties`** — Entity properties.
- **`GET /rest/api/3/project/type`** — Project type keys and descriptions.
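
A sketch of offset paging over the `{values,startAt,maxResults,total,isLast}` shape that
`/project/search` returns. The `get(path, params)` callable is an assumption (an authenticated GET
returning decoded JSON), and `paged_values` is a hypothetical name.

```python
def paged_values(get, path, page_size=50, **params):
    """Hypothetical helper: yield every item under `.values`."""
    start = 0
    while True:
        # Assumption: `get` handles auth and query-string encoding.
        page = get(path, {**params, "startAt": start, "maxResults": page_size})
        values = page["values"]
        yield from values
        if page.get("isLast") or not values:
            return
        # Advance by what actually came back, in case the page was smaller than requested.
        start += len(values)
```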

## Versions & components

- **`GET /rest/api/3/project/{keyOrId}/versions`** — All versions (unpaged — small lists).
- **`GET /rest/api/3/project/{keyOrId}/version`** — Paged version list.
- **`POST /rest/api/3/version`** — Create. Body: `{"projectId","name","description","startDate","releaseDate","released":false,"archived":false}`.
- **`GET/PUT /rest/api/3/version/{id}`** — One version (DELETE is deprecated).
- **`POST /rest/api/3/version/{id}/removeAndSwap`** — Delete a version (replaces deprecated DELETE).
- **`GET /rest/api/3/version/{id}/relatedIssueCounts`** — Counts by `fixVersion`/`affectedVersion`.
- **`GET /rest/api/3/project/{keyOrId}/components`** — All components.
- **`POST /rest/api/3/component`** — Create. Body: `{"project","name","description","leadAccountId","assigneeType"}`.
- **`GET/PUT/DELETE /rest/api/3/component/{id}`** — One component.

## Boards, sprints, epics (Agile)

All under `/rest/agile/1.0/`. Pagination: `startAt`/`maxResults`, results under `.values` (or
`.issues` for issue lists).

The `GET` issue-list endpoints below (board/backlog/sprint/epic `.../issue`) are deprecated — use
the token-paginated `/rest/software/1.0/` enhanced equivalents instead.

- **`GET /rest/agile/1.0/board`** — Boards. Params: `projectKeyOrId`, `type` (`scrum`/`kanban`/`simple`), `name`.
- **`GET /rest/agile/1.0/board/{id}`** — One board.
- **`GET /rest/agile/1.0/board/{id}/configuration`** — Column mapping, estimation field, swimlanes, filter.
- **`GET /rest/agile/1.0/board/{id}/issue`** — Issues on a board. Params: `jql` (combined with board filter), `fields`, `startAt`.
- **`GET /rest/agile/1.0/board/{id}/backlog`** — Backlog issues (not in a sprint).
- **`GET /rest/agile/1.0/board/{id}/sprint`** — Sprints. Param: `state` (`active`/`future`/`closed`).
- **`GET /rest/agile/1.0/board/{id}/epic`** — Epics. Param: `done`.
- **`GET/PUT/DELETE /rest/agile/1.0/sprint/{id}`** — One sprint. PUT body: `{"state":"active"|"closed","name","startDate","endDate","goal"}`.
- **`POST /rest/agile/1.0/sprint`** — Create. Body: `{"originBoardId","name","startDate","endDate","goal"}`.
- **`GET /rest/agile/1.0/sprint/{id}/issue`** — Issues in a sprint. Params: `jql`, `fields`.
- **`POST /rest/agile/1.0/sprint/{id}/issue`** — Move issues into a sprint. Body: `{"issues":["PROJ-1","PROJ-2"]}`. Max 50.
- **`POST /rest/agile/1.0/backlog/issue`** — Move issues to backlog. Body: `{"issues":[...]}`.
- **`GET /rest/agile/1.0/epic/{idOrKey}`** — One epic.
- **`GET/POST /rest/agile/1.0/epic/{idOrKey}/issue`** — Issues in an epic / move issues into it.
- **`GET/POST /rest/agile/1.0/epic/none/issue`** — Issues without an epic / remove issues from epics.
- **`GET/PUT /rest/agile/1.0/issue/{idOrKey}/estimation`** — Story points. Param: `boardId`. PUT body: `{"value":"5"}`.
- **`PUT /rest/agile/1.0/issue/rank`** — Re-rank. Body: `{"issues":["PROJ-2"],"rankBeforeIssue":"PROJ-1"}`.
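
Since a sprint move accepts at most 50 issues, larger moves need batching. A minimal sketch,
assuming a `post(path, body)` callable that sends an authenticated JSON POST; `move_to_sprint` is a
hypothetical name.

```python
MAX_ISSUES_PER_MOVE = 50  # limit for POST /sprint/{id}/issue


def move_to_sprint(post, sprint_id, issue_keys):
    """Hypothetical helper: move issues in batches; returns the number of requests sent."""
    keys = list(issue_keys)
    path = f"/rest/agile/1.0/sprint/{sprint_id}/issue"
    requests_sent = 0
    for start in range(0, len(keys), MAX_ISSUES_PER_MOVE):
        # Assumption: `post` raises on failure, which stops the remaining batches.
        post(path, {"issues": keys[start:start + MAX_ISSUES_PER_MOVE]})
        requests_sent += 1
    return requests_sent
```

The batches are separate requests, so a failure partway through leaves earlier batches already
moved.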

## Filters & dashboards

- **`GET /rest/api/3/filter/search`** — Saved filters. Params: `filterName`, `accountId`, `projectId`, `orderBy`.
- **`GET /rest/api/3/filter/{id}`** — One filter (includes `jql`).
- **`POST /rest/api/3/filter`** — Create. Body: `{"name","jql","description","favourite"}`.
- **`GET /rest/api/3/filter/favourite`** — Your favourites.
- **`GET /rest/api/3/dashboard`** — Dashboards. Param: `filter` (`my`/`favourite`).
- **`GET /rest/api/3/dashboard/{id}`** — One dashboard.

## Permissions & groups

- **`GET /rest/api/3/mypermissions`** — Your permissions. Params: `permissions` (comma-sep, required), `projectKey`/`issueKey`.
- **`GET /rest/api/3/permissions`** — All permission keys.
- **`POST /rest/api/3/permissions/check`** — Bulk check. Body: `{"projectPermissions":[{"permissions":["EDIT_ISSUES"],"issues":[10001]}]}`.
- **`GET /rest/api/3/group/member`** — Members of a group. Param: `groupname` or `groupId`.
- **`GET /rest/api/3/groups/picker`** — Group search. Param: `query`.
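
A sketch of a pre-flight check with `/mypermissions` before attempting a write. It assumes the
response looks like `{"permissions": {"<KEY>": {"havePermission": true}}}` and that `get(path,
params)` performs an authenticated GET; `lacking_permissions` is a hypothetical name.

```python
def lacking_permissions(get, issue_key, wanted):
    """Hypothetical helper: the subset of `wanted` the caller lacks on this issue."""
    wanted = list(wanted)
    # `permissions` is required and comma-separated.
    params = {"permissions": ",".join(wanted), "issueKey": issue_key}
    # Assumption: entries are keyed by permission and carry `havePermission`.
    granted = get("/rest/api/3/mypermissions", params)["permissions"]
    return [key for key in wanted if not granted.get(key, {}).get("havePermission")]
```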

## Webhooks

- **`GET/POST/DELETE /rest/api/3/webhook`** — Dynamic webhooks, registered by OAuth2/Connect apps. Not available with Basic-auth API tokens; create webhooks in the site admin UI instead.
- **`PUT /rest/api/3/webhook/refresh`** — Extend expiry (webhooks auto-expire after 30 days).
- **`GET /rest/api/3/webhook/failed`** — Recent failed deliveries.

## JQL reference

Clauses: `project`, `issuetype`, `status`, `statusCategory`, `priority`, `resolution`, `assignee`,
`reporter`, `creator`, `labels`, `component`, `fixVersion`, `affectedVersion`, `sprint`, `epic` (or
`"Epic Link"`), `parent`, `summary`, `description`, `comment`, `text` (full-text), `created`,
`updated`, `resolved`, `due`, `lastViewed`, `key`, `id`, `watchers`, `votes`, `cf[NNNNN]` or
`"Custom Field Name"`.

Operators: `=`, `!=`, `>`, `>=`, `<`, `<=`, `IN`, `NOT IN`, `~` (contains), `!~`, `IS EMPTY` /
`IS NOT EMPTY`, `WAS`, `WAS IN`, `WAS NOT IN`, `CHANGED`.

Functions: `currentUser()`, `membersOf("group")`, `now()`, `startOfDay()`, `endOfDay()`,
`startOfWeek()`, `startOfMonth()`, `startOfYear()`, `openSprints()`, `closedSprints()`,
`futureSprints()`, `linkedIssues("PROJ-1")`, `issueHistory()`, `watchedIssues()`, `votedIssues()`,
`currentLogin()`, `lastLogin()`, `latestReleasedVersion("PROJ")`, `unreleasedVersions()`,
`earliestUnreleasedVersion("PROJ")`, `parentEpic("PROJ-1")`.

Dates: relative offsets (`-1d`, `-1w`, `-4h`) or absolute values (`2025-06-01`, `"2025/06/01 14:30"`).

`ORDER BY <field> [ASC|DESC], <field> ...`. Logical: `AND`, `OR`, `NOT`, parentheses.
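
A sketch that combines these pieces into one query while quoting untrusted values. Both function
names are hypothetical, and the escaping (backslash before `\` and `"`) is an assumption that covers
string literals only; `~` text searches treat more characters as special.

```python
def jql_quote(value):
    """Hypothetical helper: wrap a value in a double-quoted JQL string."""
    # Assumption: escaping backslashes, then quotes, is enough for literals.
    escaped = value.replace("\\", "\\\\").replace('"', '\\"')
    return f'"{escaped}"'


def recent_open_work(project, labels):
    """Hypothetical helper: my unfinished issues updated in the last week."""
    clauses = [
        f"project = {jql_quote(project)}",
        "assignee = currentUser()",
        "statusCategory != Done",
        "updated >= -1w",
    ]
    if labels:  # skip the clause rather than emit an empty IN list
        quoted = ", ".join(jql_quote(label) for label in labels)
        clauses.append(f"labels IN ({quoted})")
    return " AND ".join(clauses) + " ORDER BY updated DESC"
```

Sending the result to `POST /rest/api/3/jql/parse` first is a cheap way to confirm it is valid.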

---

## Cross-cutting notes

**Issue keys vs IDs.** Most endpoints accept either `PROJ-123` (key) or the numeric `id`. Keys can
change if an issue is moved between projects; the numeric `id` is stable.

**Custom fields.** All custom fields appear as `customfield_NNNNN`. Get the mapping via
`/rest/api/3/field`. The `id` is stable; the display name isn't.
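
A sketch of resolving a display name to its stable `id` from the `/field` array. It assumes two
fields may share a name and refuses to guess in that case; `field_id` is a hypothetical name.

```python
def field_id(all_fields, name):
    """Hypothetical helper: map a display name to its field id."""
    ids = [field["id"] for field in all_fields if field["name"] == name]
    if len(ids) != 1:
        # Assumption: names may be missing (renamed) or duplicated.
        raise LookupError(f"{name!r} matched {ids}; use the field id directly")
    return ids[0]
```

Resolve the name once, then store and reuse the `id`.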

**Cloud vs Server.** Server/Data Center uses `/rest/api/2/`, Basic auth with username+password or a
PAT (`Authorization: Bearer`), plain-text `description`/comments (wiki markup, not ADF), and `name`
instead of `accountId` for users. This doc targets Cloud.
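
A sketch of where those differences show up in a request, for code that has to target both. The
`update_request` helper and its `cloud` flag are hypothetical.

```python
def update_request(issue_key, description, user, cloud=True):
    """Hypothetical helper: (path, body) for setting description and assignee."""
    if cloud:
        # Cloud: v3 path, ADF description, users by accountId.
        adf = {
            "type": "doc",
            "version": 1,
            "content": [
                {"type": "paragraph", "content": [{"type": "text", "text": description}]}
            ],
        }
        fields = {"description": adf, "assignee": {"accountId": user}}
        return f"/rest/api/3/issue/{issue_key}", {"fields": fields}
    # Server/Data Center: v2 path, wiki-markup string, users by name.
    fields = {"description": description, "assignee": {"name": user}}
    return f"/rest/api/2/issue/{issue_key}", {"fields": fields}
```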
